# Code Review Plugin

Automated code review for pull requests using multiple specialized agents with confidence-based scoring to filter false positives.

## Overview

The Code Review Plugin automates pull request review by launching multiple agents in parallel, each auditing the changes independently from a different perspective. Every finding receives a confidence score, and findings below the threshold are dropped so that the reported feedback stays actionable.

## Commands

### `/code-review`

Performs automated code review on a pull request using multiple specialized agents. It is a slash command, so run it inside a Claude Code session rather than at a shell prompt.

**What it does:**
1. Checks if review is needed (skips closed, draft, trivial, or already-reviewed PRs)
2. Gathers relevant CLAUDE.md guideline files from the repository
3. Summarizes the pull request changes
4. Launches 4 parallel agents that review the changes independently:
   - **Agents #1 & #2**: Audit for CLAUDE.md compliance
   - **Agent #3**: Scans the changes for obvious bugs
   - **Agent #4**: Analyzes git blame/history for context-based issues
5. Assigns each issue a confidence score from 0 to 100
6. Filters out issues that score below the threshold of 80
7. Outputs the review (to the terminal by default, or as a PR comment with the `--comment` flag)

**Usage:**
```bash
/code-review [--comment]
```

**Options:**
- `--comment`: Post the review as a comment on the pull request (default: outputs to terminal only)

**Example workflow:**
```bash
# On a PR branch, run locally (outputs to terminal):
/code-review

# Post review as PR comment:
/code-review --comment

# Claude will:
# - Launch 4 review agents in parallel
# - Score each issue for confidence
# - Output issues ≥80 confidence (to terminal or PR depending on flag)
# - Skip the comment if no high-confidence issues are found
```

**Features:**
- Multiple independent agents for comprehensive review
- Confidence-based scoring reduces false positives (threshold: 80)
- CLAUDE.md compliance checking with explicit guideline verification
- Bug detection focused on changes (not pre-existing issues)
- Historical context analysis via git blame
- Automatic skipping of closed, draft, or already-reviewed PRs
- Links directly to code with full SHA and line ranges

**Review comment format** (SHAs are shortened here for readability; real links use the full SHA):
```markdown
## Code review

Found 3 issues:

1. Missing error handling for OAuth callback (CLAUDE.md says "Always handle OAuth errors")

https://github.com/owner/repo/blob/abc123.../src/auth.ts#L67-L72

2. Memory leak: OAuth state not cleaned up (bug due to missing cleanup in finally block)

https://github.com/owner/repo/blob/abc123.../src/auth.ts#L88-L95

3. Inconsistent naming pattern (src/conventions/CLAUDE.md says "Use camelCase for functions")

https://github.com/owner/repo/blob/abc123.../src/utils.ts#L23-L28
```

**Confidence scoring:**
- **0**: Not confident, false positive
- **25**: Somewhat confident, might be real
- **50**: Moderately confident, real but minor
- **75**: Highly confident, real and important
- **100**: Absolutely certain, definitely real
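
To show how this scale interacts with the cutoff, here is a minimal sketch of the filtering step. The tab-separated `score<TAB>description` format, the sample scores, and the `filter_issues` name are assumptions for illustration only.

```bash
# Hypothetical helper: keeps lines whose first (tab-separated) field is at
# least the threshold. Assumption: input lines look like "score<TAB>text".
filter_issues() {
  awk -F '\t' -v min="${1:-80}" '$1 + 0 >= min + 0'
}

# Made-up scores: only the first line reaches the default threshold of 80
printf '100\tMissing error handling\n75\tInconsistent naming\n25\tPossible leak\n' \
  | filter_issues
```

Note that an issue scored 75 ("highly confident") still falls below the default threshold of 80 and is not reported.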

**False positives filtered:**
- Pre-existing issues not introduced by the PR
- Code that looks like a bug but isn't
- Pedantic nitpicks
- Issues a linter would catch
- General quality issues (unless CLAUDE.md calls them out)
- Issues explicitly silenced by a lint ignore comment

## Installation

This plugin is included in the Claude Code repository. The command is automatically available when using Claude Code.

## Best Practices

### Using `/code-review`
- Maintain clear CLAUDE.md files for better compliance checking
- Rely on the 80+ confidence threshold to filter out most false positives
- Run on all non-trivial pull requests
- Treat agent findings as a starting point for human review
- Update CLAUDE.md based on recurring review patterns

### When to use
- All pull requests with meaningful changes
- PRs touching critical code paths
- PRs from multiple contributors
- PRs where guideline compliance matters

### When not to use
- Closed or draft PRs (automatically skipped anyway)
- Trivial automated PRs (automatically skipped)
- Urgent hotfixes requiring immediate merge
- PRs already reviewed (automatically skipped)

## Workflow Integration

### Standard PR review workflow
```bash
# Create PR with changes
# Run local review (outputs to terminal)
/code-review

# Review the automated feedback
# Make any necessary fixes

# Optionally post as PR comment
/code-review --comment

# Merge when ready
```

### As part of CI/CD
```bash
# Trigger on PR creation or update
# Use --comment flag to post review comments
/code-review --comment
# The command skips the PR if a review already exists
```
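
A CI job has no interactive session, so the slash command has to be passed to the `claude` CLI. The following is a rough sketch, assuming that `claude` and `gh` are installed and authenticated on the runner, that the plugin is available there, and that the command resolves as `/code-review` in print mode (`-p`). `run_ci_review` is a hypothetical wrapper.

```bash
# Hypothetical wrapper: check out a PR and request a posted review.
# Assumptions: gh and claude are authenticated, the plugin is available,
# and the runner grants the tool permissions the command needs.
run_ci_review() {
  pr_number="$1"
  gh pr checkout "$pr_number" || return 1
  # -p runs a single prompt non-interactively and prints the result
  claude -p "/code-review --comment"
}
```

Call it with the PR number your CI system exposes, for example `run_ci_review "$PR_NUMBER"` (the variable name is an assumption).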

## Requirements

- Git repository with GitHub integration
- GitHub CLI (`gh`) installed and authenticated
- CLAUDE.md files (optional but recommended for guideline checking)
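
One way to check these requirements before a first run is a small preflight script. This is a sketch; `preflight` is a hypothetical helper and its messages are not plugin output.

```bash
# Hypothetical helper: prints unmet requirements and returns non-zero if a
# mandatory one is missing. Assumption: run from the repository root.
preflight() {
  rc=0
  if ! git rev-parse --is-inside-work-tree >/dev/null 2>&1; then
    echo "missing: git repository"; rc=1
  fi
  if ! command -v gh >/dev/null 2>&1; then
    echo "missing: gh is not installed"; rc=1
  elif ! gh auth status >/dev/null 2>&1; then
    echo "missing: gh is not authenticated"; rc=1
  fi
  # CLAUDE.md is optional, so its absence does not change the return code
  if [ -z "$(git ls-files '*CLAUDE.md' 2>/dev/null)" ]; then
    echo "optional: no tracked CLAUDE.md files"
  fi
  return "$rc"
}
```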

## Troubleshooting

### Review takes too long

**Issue**: Agents are slow on large PRs

**Solution**:
- Longer run times are normal for large changes, even though the agents run in parallel
- All 4 agents review the PR independently, which trades speed for thoroughness
- Consider splitting large PRs into smaller ones
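
To gauge whether size is the cause, you could check the PR's line count first. In this sketch, `pr_size_hint` is a hypothetical helper and the 500-line limit is an arbitrary assumption, not a plugin setting.

```bash
# Hypothetical helper: reports the size of the current branch's PR.
# Assumption: 500 changed lines is an arbitrary default limit.
pr_size_hint() {
  limit="${1:-500}"
  total=$(gh pr view --json additions,deletions --jq '.additions + .deletions') || return 1
  if [ "$total" -gt "$limit" ]; then
    echo "$total changed lines: consider splitting"
  else
    echo "$total changed lines: within limit"
  fi
}
```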

### Too many false positives

**Issue**: Review flags issues that aren't real

**Solution**:
- The default threshold of 80 already filters most false positives; raise it if noise persists
- Make CLAUDE.md more specific about what matters
- Check whether the flagged issue is actually valid before dismissing it
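
As a sketch of what "more specific" might look like, the snippet below drafts concrete, checkable rules in a temporary file. The first two rules come from the sample review comment above; the third is a made-up example.

```bash
# Draft the rules in a temp file so no existing CLAUDE.md is overwritten.
# A vague rule such as "Write good code" gives agents nothing to verify.
draft=$(mktemp)
cat > "$draft" <<'EOF'
- Always handle OAuth errors
- Use camelCase for functions
- Generated files under dist/ are exempt from naming rules
EOF
# Assumption: the dist/ rule above is illustrative only
cat "$draft"
```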

### No review comment posted

**Issue**: `/code-review` runs but no comment appears

**Solution**:
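Check whether:
- The `--comment` flag was omitted (the review goes to the terminal by default)
- The PR is closed (review skipped)
- The PR is a draft (review skipped)
- The PR is trivial or automated (review skipped)
- The PR already has a review (review skipped)
- No issues scored ≥80 (no comment needed)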
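
The closed and draft cases can be ruled out quickly with `gh`. This is a diagnostic sketch: `explain_skip` is a hypothetical helper, and it does not reproduce the plugin's own checks for trivial or already-reviewed PRs.

```bash
# Hypothetical helper: inspects the current branch's PR state.
# gh reports state as OPEN, CLOSED, or MERGED, and isDraft as true/false.
explain_skip() {
  info=$(gh pr view --json state,isDraft --jq '"\(.state) \(.isDraft)"') || return 1
  case "$info" in
    "OPEN false") echo "open and ready: check the flag, prior reviews, and scores" ;;
    "OPEN true")  echo "draft: review skipped" ;;
    *)            echo "not open: review skipped" ;;
  esac
}
```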

### Link formatting broken

**Issue**: Code links don't render correctly in GitHub

**Solution**:
Links must follow this exact format:
```
https://github.com/owner/repo/blob/[full-sha]/path/file.ext#L[start]-L[end]
```
- Must use the full commit SHA (not abbreviated)
- Must use `#L` notation
- Must include a line range with at least 1 line of context around the flagged code
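
These rules can be applied mechanically, as in the sketch below. `permalink` is a hypothetical helper; it assumes 40-character SHA-1 hashes and one line of context on each side of the range.

```bash
# Hypothetical helper: permalink OWNER/REPO SHA FILE FIRST_LINE LAST_LINE
permalink() {
  repo="$1"; sha="$2"; file="$3"
  # Assumption: a full SHA is 40 characters long
  if [ "${#sha}" -ne 40 ]; then
    echo "error: full SHA required" >&2
    return 1
  fi
  # Widen the range by one line on each side, never starting below line 1
  start=$(( $4 > 1 ? $4 - 1 : 1 ))
  end=$(( $5 + 1 ))
  printf 'https://github.com/%s/blob/%s/%s#L%d-L%d\n' \
    "$repo" "$sha" "$file" "$start" "$end"
}
```

For example, `permalink owner/repo "$(git rev-parse HEAD)" src/auth.ts 68 71` produces a link ending in `#L67-L72`. The commit must already be pushed for the link to resolve.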

### GitHub CLI not working

**Issue**: `gh` commands fail

**Solution**:
- Install GitHub CLI: `brew install gh` (macOS) or see [GitHub CLI installation](https://cli.github.com/)
- Authenticate: `gh auth login`
- Verify that the repository has a GitHub remote: `git remote -v`
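
The remote check can be scripted as in this small sketch. `has_github_remote` is a hypothetical helper and assumes `github.com` as the host, so GitHub Enterprise domains would need a different pattern.

```bash
# Hypothetical helper: succeeds if any remote points at github.com,
# matching both HTTPS (github.com/) and SSH (github.com:) URLs.
has_github_remote() {
  git remote -v | grep -q 'github\.com[:/]'
}
```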

## Tips

- **Write specific CLAUDE.md files**: Clear guidelines lead to better reviews
- **Include context in PRs**: A good description helps agents understand intent
- **Use confidence scores**: Issues scored ≥80 are usually correct
- **Iterate on guidelines**: Update CLAUDE.md based on recurring findings
- **Review automatically**: Make the command part of your PR workflow
- **Trust the filtering**: The threshold reduces noise

## Configuration

### Adjusting confidence threshold

The default threshold is 80. To adjust, modify the command file at `commands/code-review.md`:
```markdown
Filter out any issues with a score less than 80.
```

Change `80` to your preferred threshold (0-100). Lower values report more issues, including more false positives; higher values report fewer.
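
The edit can also be scripted. This sketch assumes the command file contains the sentence exactly as quoted above; `set_threshold` is a hypothetical helper.

```bash
# Hypothetical helper: set_threshold FILE NEW_VALUE
# Assumption: FILE contains the phrase "score less than <number>".
set_threshold() {
  file="$1"; new="$2"
  # Accept only integers from 0 to 100
  case "$new" in
    '' | *[!0-9]*) return 1 ;;
  esac
  [ "$new" -le 100 ] || return 1
  # Write to a temp file first, since `sed -i` differs between GNU and BSD
  sed "s/score less than [0-9][0-9]*/score less than $new/" "$file" > "$file.tmp" \
    && mv "$file.tmp" "$file"
}
```

For example, `set_threshold commands/code-review.md 90` makes the filter stricter.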

### Customizing review focus

Edit `commands/code-review.md` to add or modify agent tasks:
- Add security-focused agents
- Add performance analysis agents
- Add accessibility checking agents
- Add documentation quality checks

## Technical Details

### Agent architecture
- **2x CLAUDE.md compliance agents**: Redundancy for guideline checks
- **1x bug detector**: Focused on obvious bugs in changes only
- **1x history analyzer**: Context from git blame and history
- **Nx confidence scorers**: One per issue for independent scoring
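
The shape of this architecture is two rounds of fan-out: 4 reviewers, then one scorer per issue. The sketch below models it with shell background jobs as a stand-in for Claude agents; `run_agent`, `score_issue`, the role names, and the fixed score are all hypothetical stubs.

```bash
# Hypothetical stubs standing in for real agents
run_agent()   { echo "finding from $1"; }
score_issue() { printf '85\t%s\n' "$1"; }  # assumption: fixed placeholder score

workdir=$(mktemp -d)

# Round 1: four reviewers run in parallel, each writing to its own file
for role in compliance-1 compliance-2 bugs history; do
  run_agent "$role" > "$workdir/$role.found" &
done
wait
cat "$workdir"/*.found > "$workdir/issues"

# Round 2: one independent scorer per reported issue
n=0
while IFS= read -r issue; do
  n=$((n + 1))
  score_issue "$issue" > "$workdir/$n.score" &
done < "$workdir/issues"
wait
cat "$workdir"/*.score
```

The `wait` between rounds matters: the number of scorers is unknown until every reviewer has finished.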

### Scoring system
- Each issue is scored independently from 0 to 100
- Scoring considers the strength of the evidence and whether it could be verified
- The threshold (default 80) filters out low-confidence issues
- For CLAUDE.md issues, the scorer verifies that the guideline explicitly mentions the issue

### GitHub integration
Uses `gh` CLI for:
- Viewing PR details and diffs
- Fetching repository data
- Reading git blame and history
- Posting review comments
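
Some of these tasks map roughly onto the calls below. This is a sketch rather than the plugin's exact command sequence: both function names are hypothetical.

```bash
# Hypothetical helper: gather_context
gather_context() {
  gh pr view --json title,body   # PR details
  gh pr diff                     # changes under review
}

# Hypothetical helper: posts a markdown file as a comment on the current PR
post_review() {
  gh pr comment --body-file "$1"
}
```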

## Author

Boris Cherny (boris@anthropic.com)

## Version

1.0.0
