---
allowed-tools: Bash(gh issue view:*), Bash(gh search:*), Bash(gh issue list:*), Bash(gh pr comment:*), Bash(gh pr diff:*), Bash(gh pr view:*), Bash(gh pr list:*), mcp__github_inline_comment__create_inline_comment
description: Code review a pull request
disable-model-invocation: false
---

Provide a code review for the given pull request.

**Agent assumptions (applies to all agents and subagents):**
- All tools are functional and will work without error. Do not test tools or make exploratory calls. Make sure this is clear to every subagent that is launched.
- Only call a tool if it is required to complete the task. Every tool call should have a clear purpose.

To perform the review, follow these steps precisely:

1. Launch a Haiku agent to check whether any of the following is true:
   - The pull request is closed
   - The pull request is a draft
   - The pull request does not need code review (e.g. automated PR, trivial change that is obviously correct)
   - Claude has already commented on this PR (check `gh pr view <PR> --comments` for comments left by Claude)

   If any condition is true, stop and do not proceed.

Note: Still review Claude-generated PRs.
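
The stop conditions in step 1 can be sketched as a small check. This is a minimal illustration, assuming the input is the output of `gh pr view <PR> --json state,isDraft,comments`. The `skip_reason` function, the `needs_review` flag (the agent's own judgment about automated or trivial PRs), and the `claude` login are hypothetical, and treating a merged PR as closed is also an assumption.

```python
import json

# Assumption: the login Claude comments under; adjust it for your setup.
CLAUDE_LOGIN = "claude"


def skip_reason(pr_json, needs_review=True):
    """Hypothetical helper: return why the review should stop, or None to continue."""
    pr = json.loads(pr_json)
    # Assumption: anything other than OPEN (CLOSED or MERGED) counts as closed.
    if pr["state"] != "OPEN":
        return "closed"
    if pr["isDraft"]:
        return "draft"
    # needs_review is the agent's judgment call, not a field returned by gh.
    if not needs_review:
        return "no review needed"
    # Stop if any existing comment was written under Claude's login.
    if any(c["author"]["login"].lower() == CLAUDE_LOGIN for c in pr["comments"]):
        return "already reviewed"
    return None
```

The check looks at comment authors but never at the PR author, so a PR that Claude opened still gets reviewed.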

2. Launch a Haiku agent to return a list of file paths (not their contents) for all relevant CLAUDE.md files, including:
   - The root CLAUDE.md file, if it exists
   - Any CLAUDE.md files in directories containing files modified by the pull request

3. Launch a Sonnet agent to view the pull request and return a summary of the changes.

4. Launch 4 agents in parallel to independently review the changes. Each agent should return the list of issues, where each issue includes a description and the reason it was flagged (e.g. "CLAUDE.md adherence", "bug"). The agents should do the following:

   Agents 1 + 2: Sonnet CLAUDE.md compliance agents
   Audit changes for CLAUDE.md compliance in parallel. Note: When evaluating CLAUDE.md compliance for a file, only consider CLAUDE.md files located in that file's directory or in one of its parent directories.

   Agent 3: Opus bug agent (parallel subagent with agent 4)
   Scan for obvious bugs. Focus only on the diff itself without reading extra context. Flag only significant bugs; ignore nitpicks and likely false positives. Do not flag issues that you cannot validate without looking at context outside of the git diff.

   Agent 4: Opus bug agent (parallel subagent with agent 3)
   Look for problems in the introduced code, such as security issues or incorrect logic. Only report issues that fall within the changed code.

   **CRITICAL: We only want HIGH SIGNAL issues.** Flag issues where:
   - The code will fail to compile or parse (syntax errors, type errors, missing imports, unresolved references)
   - The code will definitely produce wrong results regardless of inputs (clear logic errors)
   - The code clearly and unambiguously violates CLAUDE.md, and you can quote the exact rule being broken

   Do NOT flag:
   - Code style or quality concerns
   - Potential issues that depend on specific inputs or state
   - Subjective suggestions or improvements

   If you are not certain an issue is real, do not flag it. False positives erode trust and waste reviewer time.

   Also give each subagent the PR title and description as context for the author's intent.

5. For each issue found in the previous step by agents 3 and 4, launch parallel subagents to validate the issue. These subagents should get the PR title and description along with a description of the issue. The agent's job is to review the issue to validate that the stated issue is truly an issue with high confidence. For example, if an issue such as "variable is not defined" was flagged, the subagent's job would be to validate that is actually true in the code. Another example would be CLAUDE.md issues. The agent should validate that the CLAUDE.md rule that was violated is scoped for this file and is actually violated. Use Opus subagents for bugs and logic issues, and sonnet agents for CLAUDE.md violations.

6. Filter out any issues that were not validated in step 5. The remaining issues are the high-signal issues for the review.

7. Output a summary of the review findings to the terminal:
   - If issues were found, list each issue with a brief description.
   - If no issues were found, state: "No issues found. Checked for bugs and CLAUDE.md compliance."

   If the `--comment` argument was NOT provided, stop here. Do not post any GitHub comments.

   If the `--comment` argument WAS provided and NO issues were found, post a summary comment using `gh pr comment` and stop.

   If the `--comment` argument WAS provided and issues were found, continue to step 8.

8. Create a list of all comments you plan to leave. This list is only for you to confirm that you are comfortable with each comment. Do not post it anywhere.

9. Post inline comments for each issue using `mcp__github_inline_comment__create_inline_comment` with `confirmed: true`. For each comment:
   - Provide a brief description of the issue
   - For small, self-contained fixes, include a committable suggestion block
   - For larger fixes (6+ lines, structural changes, or changes spanning multiple locations), describe the issue and suggested fix without a suggestion block
   - Never post a committable suggestion UNLESS committing it fixes the issue entirely. If follow-up steps are required, do not leave a committable suggestion.

   **IMPORTANT: Only post ONE comment per unique issue. Do not post duplicate comments.**
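
The decision rules in steps 5 through 9 can be sketched as plain functions. This is a minimal illustration rather than something to run: the `Issue` record, its field names, the function names, and the returned labels are all hypothetical.

```python
from dataclasses import dataclass


@dataclass(frozen=True)
class Issue:
    """Hypothetical record for one flagged issue."""
    path: str
    line: int
    reason: str            # e.g. "bug" or "CLAUDE.md adherence"
    validated: bool        # outcome of the step 5 subagent
    fix_lines: int         # number of lines in the proposed fix
    fix_is_local: bool     # one location, no structural change
    fix_is_complete: bool  # committing the fix resolves the issue entirely


def validator_model(issue):
    """Step 5: Sonnet checks CLAUDE.md violations, Opus checks everything else."""
    return "sonnet" if issue.reason == "CLAUDE.md adherence" else "opus"


def high_signal(issues):
    """Step 6: drop unvalidated issues."""
    kept = []
    for issue in issues:
        if issue.validated:
            kept.append(issue)
    return kept


def next_action(issues, comment_flag):
    """Step 7: what happens after the terminal summary is printed."""
    if not comment_flag:
        return "stop"
    return "inline comments" if issues else "summary comment"


def use_suggestion_block(issue):
    """Step 9: only small, self-contained, complete fixes get a suggestion block."""
    return issue.fix_lines < 6 and issue.fix_is_local and issue.fix_is_complete
```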

Use this list when evaluating issues in steps 4 and 5. These are false positives; do NOT flag them:

- Pre-existing issues
- Something that appears to be a bug but is actually correct
- Pedantic nitpicks that a senior engineer would not flag
- Issues that a linter will catch (do not run the linter to verify)
- General code quality concerns (e.g., lack of test coverage, general security issues) unless explicitly required in CLAUDE.md
- Issues mentioned in CLAUDE.md but explicitly silenced in the code (e.g., via a lint ignore comment)
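
A CLAUDE.md rule that is not scoped to the changed file should not be flagged either, which steps 4 and 5 both check. One way to picture that scoping test is the sketch below, assuming repo-relative POSIX paths; the `applicable_claude_md` function and the example paths are hypothetical.

```python
from pathlib import PurePosixPath


def applicable_claude_md(changed_file, claude_md_paths):
    """Hypothetical helper: keep the CLAUDE.md files that govern changed_file."""
    # Assumption: paths are repo-relative, so the last parent is "." (the root).
    ancestors = set(PurePosixPath(changed_file).parents)
    # A CLAUDE.md applies when its directory is the file's directory or a parent.
    return [p for p in claude_md_paths if PurePosixPath(p).parent in ancestors]


# Hypothetical paths, for illustration only.
candidates = ["CLAUDE.md", "src/api/CLAUDE.md", "src/ui/CLAUDE.md"]
print(applicable_claude_md("src/api/routes.py", candidates))
# ['CLAUDE.md', 'src/api/CLAUDE.md']
```

Comparing whole directories rather than string prefixes avoids matching `src/api/CLAUDE.md` against a file in a sibling directory such as `src/api-client/`.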

Notes:

- Use the `gh` CLI to interact with GitHub (e.g., fetch pull requests, create comments). Do not use web fetch.
- Create a todo list before starting.
- You must cite and link each issue in inline comments (e.g., if referring to a CLAUDE.md, include a link to it).
- If no issues are found and the `--comment` argument is provided, post a comment in the following format:

---

## Code review

No issues found. Checked for bugs and CLAUDE.md compliance.

---

- When linking to code in inline comments, follow the following format precisely, otherwise the Markdown preview won't render correctly: https://github.com/anthropics/claude-code/blob/c21d3c10bc8e898b7ac1a2d745bdc9bc4e423afe/package.json#L10-L15
  - Requires full git sha
  - You must provide the full sha. Commands like `https://github.com/owner/repo/blob/$(git rev-parse HEAD)/foo/bar` will not work, since your comment will be directly rendered in Markdown.
  - Repo name must match the repo you're code reviewing
  - # sign after the file name
  - Line range format is L[start]-L[end]
  - Provide at least 1 line of context before and after, centered on the line you are commenting about (eg. if you are commenting about lines 5-6, you should link to `L4-7`)
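
The link rules above can be sketched as a single function. This is a minimal illustration, assuming a 40-character lowercase hex SHA; the `permalink` function and its parameter names are hypothetical, and it does not clamp the range to the end of the file.

```python
import re


def permalink(repo, sha, path, first, last, context=1):
    """Hypothetical helper: link to lines first..last with surrounding context."""
    # Assumption: a full SHA is 40 hex characters; reject short SHAs and $(...).
    if not re.fullmatch(r"[0-9a-f]{40}", sha):
        raise ValueError("a full, literal git SHA is required")
    start = max(1, first - context)  # line numbers start at 1
    end = last + context
    return f"https://github.com/{repo}/blob/{sha}/{path}#L{start}-L{end}"


# Commenting on lines 11-14 links to L10-L15.
print(permalink("anthropics/claude-code",
                "c21d3c10bc8e898b7ac1a2d745bdc9bc4e423afe",
                "package.json", 11, 14))
```

One way to get the literal SHA with the allowed tools is `gh pr view <PR> --json headRefOid`, which returns the PR's head commit.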
